## Claude Code Report

## 🚀 System Initialization

**Available Tools:** 8 tools loaded

---

I'll help you with this task. Let me start by examining the file to understand what needs to be changed.

### 🔧 `Read`

**Parameters:**
```json
{
  "file_path": "/path/to/sample/file.py"
}
```

**Result:**
```python
def example_function():
    print("Debug message")  # This should be removed
    return "Hello World"

if __name__ == "__main__":
    result = example_function()
    print(result)
```

*Token usage: 150 input, 75 output*

---

I can see the debug print statement that needs to be removed. Let me fix this by editing the file.

### 🔧 `Edit`

**Parameters:**
```json
{
  "file_path": "/path/to/sample/file.py",
  "old_string": "def example_function():\n    print(\"Debug message\")  # This should be removed\n    return \"Hello World\"",
  "new_string": "def example_function():\n    return \"Hello World\""
}
```

**→** File successfully edited. The debug print statement has been removed.
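
The effect of this edit can be sketched as a plain string substitution, using the file contents from the `Read` result and the `old_string`/`new_string` values from the `Edit` parameters. This is a minimal sketch: `apply_edit` is a hypothetical helper.

```python
def apply_edit(text: str, old_string: str, new_string: str) -> str:
    """Hypothetical helper: replace old_string with new_string in text."""
    return text.replace(old_string, new_string)


# File contents as returned by the Read call.
source = '''def example_function():
    print("Debug message")  # This should be removed
    return "Hello World"

if __name__ == "__main__":
    result = example_function()
    print(result)
'''

# Values taken from the Edit parameters.
old_string = (
    'def example_function():\n'
    '    print("Debug message")  # This should be removed\n'
    '    return "Hello World"'
)
new_string = 'def example_function():\n    return "Hello World"'

edited = apply_edit(source, old_string, new_string)
print(edited)
```

Including the `def` and `return` lines in `old_string` ties the match to this one function, so the `print(result)` call in the `__main__` block is left alone.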

*Token usage: 300 input, 50 output*

---

Perfect! I've successfully removed the debug print statement from the function. Let me now create a pull request comment to document this change.

### 🔧 `mcp__github__add_pull_request_review_comment`

**Parameters:**
```json
{
  "owner": "example-org",
  "repo": "example-repo",
  "pull_number": 123,
  "body": "Removed debug print statement as requested.",
  "commit_id": "abc123def456",
  "path": "sample/file.py",
  "line": 2
}
```

**→** Successfully posted review comment to PR #123

*Token usage: 225 input, 80 output*

---

Great! I've successfully completed the requested task:

1. ✅ Located the debug print statement in the file
2. ✅ Removed the print statement while preserving the function logic
3. ✅ Added a review comment documenting the change

The debug print statement has been removed as requested by the reviewers.

*Token usage: 270 input, 60 output*

---

## ✅ Final Result

Successfully removed debug print statement from file and added review comment to document the change.

**Cost:** $0.0347 | **Duration:** 18.8s
